# MCP server (TypeScript) × Claude Managed Agents

This MCP server exposes Managed Agents session primitives as tools. Two entrypoints share one tool set: `src/server.ts` (stdio → Claude Desktop and Claude Code) and `src/server-http.ts` (Streamable HTTP → claude.ai custom connector).

## When the user asks to set this up, extend it, or debug it

1. **Invoke `/claude-api` first.** That skill loads the full Managed Agents API reference (agents, sessions, events, environments). Use it as the source of truth for any SDK call. Don't guess field names.
2. **Read `./skill.md`** and walk the user through it. First ask which client they're targeting (Claude Desktop or Claude Code → stdio path, claude.ai → HTTP + deploy + connector path), then follow that path's checklist. Both paths end with the same `send_message → wait_for_idle` loop and relay-mode Project instructions. For the HTTP path, do not skip the "What the token can reach" section: make sure `ALLOWED_AGENT_IDS` is set before anything is deployed.
3. **Adding a tool?** Write the SDK call in `src/managed-agents.ts`, then register it in `src/tools.ts` with a zod schema and a scope (`"agent"`, `"session"`, or `"listing"`). The scope is what triggers the `ALLOWED_AGENT_IDS` check, and registration throws if the scope doesn't match the schema. A `"listing"` tool takes no ID to check, so it has to filter its own results the way `listAgents` does. See the table in `skill.md` for what is deliberately **not** exposed (destructive ops, secrets).
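
The scope rule in step 3 can be sketched as below. This is a minimal, dependency-free model, not the code in `src/tools.ts`: a list of field names stands in for the zod schema, and handlers are synchronous for brevity. The names `makeRegistry` and `agentOfSession` and the sample IDs are this sketch's own, so check the real file before copying any of them.

```typescript
type Scope = "agent" | "session" | "listing";
type Args = Record<string, string>;

interface ToolDef {
  name: string;
  scope: Scope;
  fields: string[]; // stand-in for the keys of the zod schema
  run: (args: Args) => unknown;
}

// Hypothetical helper. `allowed` plays the role of ALLOWED_AGENT_IDS;
// `agentOfSession` maps a session ID to the agent that owns it.
function makeRegistry(
  allowed: Set<string>,
  agentOfSession: (sessionId: string) => string,
) {
  const tools = new Map<string, (args: Args) => unknown>();

  function register(def: ToolDef): void {
    const hasAgent = def.fields.includes("agent_id");
    const hasSession = def.fields.includes("session_id");
    // The scope has to match the schema; a "listing" tool takes no ID.
    const matches =
      hasAgent === (def.scope === "agent") &&
      hasSession === (def.scope === "session");
    if (!matches) {
      throw new Error(`${def.name}: scope "${def.scope}" does not match schema`);
    }

    tools.set(def.name, (args) => {
      // "listing" has no ID to check, so its handler must filter for itself.
      if (def.scope !== "listing") {
        const agentId =
          def.scope === "agent" ? args.agent_id : agentOfSession(args.session_id);
        if (!allowed.has(agentId)) {
          throw new Error("not available through this server");
        }
      }
      return def.run(args);
    });
  }

  function call(name: string, args: Args): unknown {
    const tool = tools.get(name);
    if (!tool) throw new Error(`unknown tool: ${name}`);
    return tool(args);
  }

  return { register, call };
}

// Usage with made-up IDs.
const allowed = new Set(["agent_a"]);
const sessionOwner: Record<string, string> = { s1: "agent_a", s2: "agent_b" };
const registry = makeRegistry(allowed, (id) => sessionOwner[id]);

registry.register({
  name: "send_message",
  scope: "session",
  fields: ["session_id"],
  run: (args) => `sent to ${args.session_id}`,
});

registry.register({
  name: "list_agents",
  scope: "listing",
  fields: [],
  // The filter here is the only thing keeping other agents out of the result.
  run: () => ["agent_a", "agent_b"].filter((id) => allowed.has(id)),
});
```

Checking the scope against the schema at registration means a mislabeled tool fails at startup instead of silently skipping the allowlist when called.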

This quickstart creates no agents, so there is no `agents/` directory. It needs one environment, created once from `environment.yaml` (the command is in that file and in `README.md`).

Commands: `bun run stdio` (Claude Desktop, Claude Code), `bun run http` (claude.ai), `bun run typecheck`.
