# MCP server (TypeScript) × Claude Managed Agents

A thin [MCP](https://modelcontextprotocol.io) server that wraps the Claude [Managed Agents](https://platform.claude.com/docs/en/managed-agents/overview) Sessions API, so Claude Desktop, Claude Code, **or** claude.ai can start and chat with the agents already in your workspace as if they were tools.

```
User ─▶ Claude (Desktop, Code, or claude.ai) ─▶ MCP: send_message + wait_for_idle ─▶ session
  ▲                                                                                    │
  └────────────────────────── agent's reply ◀─── stream-to-idle ◀──────────────────────┘
```

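The server exposes nine tools. Eight each wrap a single Managed Agents endpoint (`send_message` and `interrupt` share one). The ninth, `wait_for_idle`, is a shim that turns the session's server-sent events (SSE) stream into one request/response call. Both transports use the same handlers.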
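
A minimal sketch of the stream-to-idle idea behind `wait_for_idle`: read events in order, collect the agent's text, and return once the session goes idle. It reads `agent.message` and `session.status_idle` events. The function name is this sketch's own, and this is not the code in `src/managed-agents.ts`.

```typescript
// Only the fields this sketch reads; "other" stands in for every other event type.
type SessionEvent =
  | { type: "agent.message"; content: { type: string; text?: string }[] }
  | { type: "session.status_idle"; stop_reason: { type: string } }
  | { type: "other" };

// Hypothetical helper: collapse an event stream into a single reply.
async function collectUntilIdle(
  events: AsyncIterable<SessionEvent>,
): Promise<{ text: string; stopReason: string }> {
  const parts: string[] = [];
  for await (const event of events) {
    if (event.type === "agent.message") {
      for (const block of event.content) {
        if (block.type === "text" && block.text) parts.push(block.text);
      }
    } else if (event.type === "session.status_idle") {
      // `requires_action` means the agent is waiting on the client, so check stopReason.
      // Returning from inside `for await` also closes the underlying iterator.
      return { text: parts.join("\n"), stopReason: event.stop_reason.type };
    }
    // Any other event type is ignored.
  }
  throw new Error("stream ended before the session went idle");
}
```

Throwing when the stream ends early keeps a dropped connection from looking like a finished reply.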

This server is the remote-control shape: it exposes every agent its credentials can reach and drives them through the raw session primitives, from TypeScript, over stdio or HTTP. The other common shape publishes one agent as a purpose-built tool, such as `ask_research_specialist`, with per-caller keys and a continuation token for turns that outlast the client's timeout. Build the single-tool shape to hand one agent to other agent platforms. Use this server to operate your own workspace from a chat window.

## Quickstart

Needs [Bun](https://bun.sh/), the [`ant` CLI](https://platform.claude.com/docs/en/cli-sdks-libraries/cli/quickstart) 2.0 or later (`brew install anthropics/tap/ant`), and Anthropic auth: `ant auth login` once, or an API key from [platform.claude.com](https://platform.claude.com/).

```bash
cd managed-agents/mcp-server-typescript
bun install
claude "walk me through setting this up"   # reads skill.md and drives the rest
```

Claude asks which client you're targeting and follows that path:

| Client | Transport | Entrypoint |
|---|---|---|
| **Claude Desktop / Claude Code** | stdio (local process) | `src/server.ts` |
| **claude.ai** (custom connector) | Streamable HTTP (deployed URL + bearer token) | `src/server-http.ts` |

Or by hand, for the stdio path:

```bash
ant auth login            # or put ANTHROPIC_API_KEY in .env (cp .env.example .env)
# create the environment and append its ID to .env
printf 'CLAUDE_ENVIRONMENT_ID=%s\n' \
  "$(ant beta:environments create --transform id --raw-output < environment.yaml)" >> .env
# register the stdio server with Claude Code, using absolute paths
claude mcp add managed-agents -- bun --env-file="$PWD/.env" run "$PWD/src/server.ts"
```

This quickstart creates no agents. There is no `agents/` directory and no `setup.sh`, because the server drives the agents already in your workspace. The server needs one environment, which the second command creates from [`environment.yaml`](environment.yaml). If the workspace has no agents yet, first run `./agents/setup.sh` in a sibling quickstart such as [`../slack`](../slack) or [`../chat-sdk`](../chat-sdk).
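
`claude mcp add` registers the server with Claude Code only. As a sketch, the snippet below builds the entry for Claude Desktop, whose config file lists the server under `mcpServers` with a `command`, `args`, and `env`. Desktop does not read your shell's environment or `.env`, so the values go in the `env` block. The `desktopEntry` helper, both paths, and both `env` values are placeholders; `skill.md` is the reference for the actual setup.

```typescript
// Hypothetical helper: the Claude Desktop entry from `skill.md`, as a config object.
// Uses the `mcpServers` / `command` / `args` / `env` layout of Claude Desktop's config file.
function desktopEntry(projectDir: string, bunPath: string) {
  return {
    mcpServers: {
      "managed-agents": {
        command: bunPath,
        args: ["run", `${projectDir}/src/server.ts`],
        env: {
          ANTHROPIC_API_KEY: "<your key>",
          CLAUDE_ENVIRONMENT_ID: "<your environment ID>",
        },
      },
    },
  };
}

// Placeholder paths: replace both with absolute paths on your machine.
console.log(JSON.stringify(desktopEntry("/path/to/mcp-server-typescript", "/path/to/bun"), null, 2));
```

Absolute paths matter here because a desktop app may not share your shell's working directory or `PATH`.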

## Before you put it on a network

The HTTP server's bearer token lets its holder list, read, and run **every agent in the workspace** the server's Anthropic credentials belong to, and the bill goes to those credentials. Two settings narrow that, and both are in `.env.example`:

- **`ALLOWED_AGENT_IDS`**: a comma-separated list of agent IDs. When set, `list_agents` returns only those, `get_agent` and `create_session` refuse anything else, and every tool that takes a `session_id` first checks that the session belongs to one of them. Set it before you deploy.
- **`ALLOWED_HOSTS`**: the public hostname clients will use. The server binds `127.0.0.1` by default and refuses to start on another `HOST` until this is set.

See `skill.md`, "What the token can reach", for the rest.
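
The two settings can be sketched as follows. All function names are hypothetical, `lookupAgentId` stands in for whatever call resolves a session's agent, and `listAll` and `getAgent` stand in for the agent calls; the real checks live in `src/scope.ts` and `src/server-http.ts` and may differ.

```typescript
// Parse a comma-separated setting; null when it lists nothing.
function parseList(raw: string | undefined): Set<string> | null {
  const items = (raw ?? "").split(",").map((s) => s.trim()).filter((s) => s.length > 0);
  return items.length > 0 ? new Set(items) : null;
}

// get_agent / create_session: refuse any ID outside the allowlist.
function assertAgentAllowed(allowed: Set<string> | null, agentId: string): void {
  if (allowed !== null && !allowed.has(agentId)) {
    throw new Error("not available through this server");
  }
}

// list_agents: fetch exactly the allowed agents and nothing else.
async function listAgents<T>(
  allowed: Set<string> | null,
  listAll: () => Promise<T[]>,
  getAgent: (agentId: string) => Promise<T>,
): Promise<T[]> {
  return allowed === null ? listAll() : Promise.all([...allowed].map((id) => getAgent(id)));
}

// Tools taking a session_id: resolve the owning agent, then apply the same check.
// `lookupAgentId` is a hypothetical stand-in for the session lookup.
async function assertSessionAllowed(
  allowed: Set<string> | null,
  sessionId: string,
  lookupAgentId: (sessionId: string) => Promise<string>,
): Promise<void> {
  if (allowed === null) return;
  assertAgentAllowed(allowed, await lookupAgentId(sessionId));
}

// Startup: default to loopback, and require ALLOWED_HOSTS for any other bind address.
function resolveBindHost(host: string | undefined, allowedHosts: Set<string> | null): string {
  const bind = host ?? "127.0.0.1";
  if (bind !== "127.0.0.1" && allowedHosts === null) {
    throw new Error(`FATAL: HOST=${bind} is not loopback, so ALLOWED_HOSTS is required`);
  }
  return bind;
}
```

The session check closes the gap the agent check alone would leave: without it, a caller holding a session ID could drive an agent that is not on the list.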

## Tools

| Tool | Managed Agents endpoint |
|---|---|
| `list_agents` / `get_agent` | `GET /v1/agents[/{id}]` |
| `create_session` | `POST /v1/sessions` |
| `send_message` / `interrupt` | `POST /v1/sessions/{id}/events` |
| `get_session` | `GET /v1/sessions/{id}` |
| `list_events` | `GET /v1/sessions/{id}/events` |
| `archive_session` | `POST /v1/sessions/{id}/archive` |
| **`wait_for_idle`** | streams `…/events/stream` until idle, returns reply text and why the turn stopped |

## Files

| File | Purpose |
|---|---|
| `environment.yaml` | The one resource this quickstart creates: the environment sessions boot from |
| `src/scope.ts` | ID validation and the `ALLOWED_AGENT_IDS` check every tool goes through |
| `src/managed-agents.ts` | Anthropic SDK calls, shared by both transports |
| `src/tools.ts` | The nine tool registrations, each declaring what it touches, shared by both transports |
| `src/server.ts` | stdio entrypoint |
| `src/server-http.ts` | HTTP entrypoint: bearer auth, Host and Origin checks, loopback by default |
| `Dockerfile` | Fly / Railway / Render / Cloud Run deploy for the HTTP path |
| `skill.md` | Mental model, setup for both clients, gotchas, debugging |
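
A minimal sketch of the per-request checks listed for `src/server-http.ts` (bearer auth, Host, Origin). The server answers 421 to a `Host` it was not told about (the loopback names by default, or `ALLOWED_HOSTS`) and 403 to an `Origin` not in `ALLOWED_ORIGINS`. The function names and the order of the checks are this sketch's own, not the file's actual contents.

```typescript
import { createHash, timingSafeEqual } from "node:crypto";

// Hash both sides so timingSafeEqual always receives equal-length buffers.
function sameSecret(a: string, b: string): boolean {
  const digest = (s: string) => createHash("sha256").update(s).digest();
  return timingSafeEqual(digest(a), digest(b));
}

// Hostname without the port, or null if the value does not parse as a URL.
function hostnameOf(url: string): string | null {
  try {
    return new URL(url).hostname;
  } catch {
    return null;
  }
}

// Hypothetical gate: returns a rejection status, or null to let the request through.
// Expects lowercase header names and separate allowlists for Host and Origin.
function rejectRequest(
  headers: Record<string, string | undefined>,
  token: string,
  allowedHosts: Set<string>,
  allowedOrigins: Set<string>,
): 401 | 403 | 421 | null {
  const host = hostnameOf(`http://${headers.host ?? ""}`);
  if (host === null || !allowedHosts.has(host)) return 421;

  // Non-browser clients often omit Origin, so it is checked only when present.
  if (headers.origin !== undefined && !allowedOrigins.has(headers.origin)) return 403;

  return sameSecret(headers.authorization ?? "", `Bearer ${token}`) ? null : 401;
}
```

Host and Origin checks are a common defense against DNS rebinding, where a web page in the user's browser reaches a server bound to loopback.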

Requires `@anthropic-ai/sdk` ≥ 1.0.0. `bun.lock` is committed because the Docker build installs from it with `--frozen-lockfile`.
