# Setup tips & tricks: Claude Managed Agents as an MCP server

Things that aren't obvious from the docs and tend to cost debugging time.

---

## Mental model

### Claude Desktop is the frontend, Managed Agents is the backend

The Claude you're typing to in Desktop is a **relay**. It calls `send_message` with your words, calls `wait_for_idle` to block until the managed agent finishes, then shows you the reply. The work itself (tool use, code execution, repo edits) happens in the Managed Agents session, not in Desktop.

### Eight 1:1 tools, one shim

`list_agents`, `get_agent`, `create_session`, `send_message`, `interrupt`, `get_session`, `list_events`, and `archive_session` are straight endpoint wrappers. `wait_for_idle` is the only tool with logic of its own: MCP is request/response and a Managed Agents turn completes over SSE, so something has to consume the stream until idle inside a single tool call.
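
A minimal sketch of that shim, folding a stream into one return value. `StreamEvent` and `streamToIdle` are this sketch's own names. The deadline and the non-idle statuses are left out.

```typescript
// Trimmed event shapes: the real stream has more types and fields.
type StreamEvent =
  | { id: string; type: "agent.message"; content: { type: "text"; text: string }[] }
  | { id: string; type: "agent.tool_use" }
  | { id: string; type: "session.status_idle" };

// Consume events until the turn goes idle, then return a single value
// that a request/response tool call can hand back.
async function streamToIdle(stream: AsyncIterable<StreamEvent>) {
  const parts: string[] = [];
  let lastEventId: string | undefined;
  let reachedIdle = false;
  for await (const ev of stream) {
    lastEventId = ev.id;
    if (ev.type === "agent.message") {
      for (const block of ev.content) {
        if (block.type === "text") parts.push(block.text);
      }
    }
    if (ev.type === "session.status_idle") {
      reachedIdle = true;
      break; // leaving for-await early closes the iterator
    }
  }
  return { reachedIdle, reply: parts.join("\n"), lastEventId };
}
```

A turn made only of tool calls comes back with an empty `reply`.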

### `session_id` is the only state, and Claude holds it

`create_session` returns it, and Claude passes it to every later call. The MCP server itself is stateless.

### Two transports, one tool set

`src/tools.ts` registers the nine tools. `src/server.ts` serves them over stdio (Claude Desktop or Claude Code spawns it as a subprocess). `src/server-http.ts` serves them over Streamable HTTP (claude.ai reaches it over the network). Pick one.
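
A dependency-free sketch of the split: one dispatcher, two thin adapters. It swaps MCP's JSON-RPC messages for a simplified `{ tool, args }` shape, and every name except `get_session` and `session_id` is hypothetical.

```typescript
// Simplified stand-in for MCP messages (assumption): { tool, args } in,
// { result } or { error } out.
type ToolHandler = (args: Record<string, unknown>) => unknown;

const toolSet = new Map<string, ToolHandler>([
  ["get_session", (args) => ({ id: args.session_id })], // stub handler
]);

// Transport-agnostic core: a JSON string in, a JSON string out.
function dispatch(raw: string): string {
  const { tool, args } = JSON.parse(raw) as { tool: string; args: Record<string, unknown> };
  const handler = toolSet.get(tool);
  return JSON.stringify(handler ? { result: handler(args) } : { error: "unknown tool" });
}

// stdio adapter: one line in, one newline-terminated line out.
const overStdio = (line: string): string => dispatch(line) + "\n";

// HTTP adapter: request body in, JSON response out.
const overHttp = async (req: Request): Promise<Response> =>
  new Response(dispatch(await req.text()), {
    headers: { "content-type": "application/json" },
  });
```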

### No agents are created here

This server drives the agents already in your workspace. Create and update them with the `ant` CLI, the Console, or another quickstart's `./agents/setup.sh`. The one resource it needs is an environment, because `sessions.create` takes an `environment_id`. `environment.yaml` defines it.

---

## Setup: Claude Desktop or Claude Code (stdio, local)

1. **Auth and environment** (one time):
   ```bash
   ant auth login            # or: cp .env.example .env and set ANTHROPIC_API_KEY
   printf 'CLAUDE_ENVIRONMENT_ID=%s\n' \
     "$(ant beta:environments create --transform id --raw-output < environment.yaml)" >> .env
   ```
2. **Agents**: if the workspace has none, run `./agents/setup.sh` in `../slack` or `../chat-sdk`. Optionally list the IDs you want reachable in `ALLOWED_AGENT_IDS` in `.env`.
3. **Register with Claude Code**:
   ```bash
   claude mcp add managed-agents -- bun --env-file="$PWD/.env" run "$PWD/src/server.ts"
   ```
   **Or with Claude Desktop**: add this to `~/Library/Application Support/Claude/claude_desktop_config.json` (macOS) and restart Desktop. Desktop does not read your shell's environment or `.env`, so the values go in the `env` block:
   ```json
   {
     "mcpServers": {
       "managed-agents": {
         "command": "/absolute/path/to/bun",
         "args": ["run", "/absolute/path/to/managed-agents/mcp-server-typescript/src/server.ts"],
         "env": {
           "ANTHROPIC_API_KEY": "<your key>",
           "CLAUDE_ENVIRONMENT_ID": "<from step 1>"
         }
       }
     }
   }
   ```
4. **Test**: in a new chat, ask *"list my managed agents, start a session with the first one, and relay this message to it: hello."*
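
If the Desktop config already lists other servers, pasting the JSON from step 3 over the file would drop them. A sketch of merging the entry in instead, with `withManagedAgents` and its option names as hypothetical helpers and POSIX-style absolute paths assumed:

```typescript
type DesktopConfig = { mcpServers?: Record<string, unknown>; [key: string]: unknown };

// Hypothetical helper: returns a new config and keeps existing servers.
function withManagedAgents(
  config: DesktopConfig,
  opts: { bunPath: string; serverPath: string; apiKey: string; environmentId: string },
): DesktopConfig {
  for (const p of [opts.bunPath, opts.serverPath]) {
    // Assumes macOS-style paths, where absolute means a leading slash.
    if (!p.startsWith("/")) throw new Error(`path must be absolute: ${p}`);
  }
  return {
    ...config,
    mcpServers: {
      ...config.mcpServers,
      "managed-agents": {
        command: opts.bunPath,
        args: ["run", opts.serverPath],
        env: {
          ANTHROPIC_API_KEY: opts.apiKey,
          CLAUDE_ENVIRONMENT_ID: opts.environmentId,
        },
      },
    },
  };
}
```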

---

## Setup: claude.ai (Streamable HTTP, remote)

Same tools, but the server runs at a public URL and claude.ai connects to it as a custom connector. Read "What the token can reach" below before step 3.

1. **Token**: generate it and keep it. The server refuses to start without one of at least 32 characters.
   ```bash
   echo "MANAGED_AGENTS_MCP_TOKEN=$(openssl rand -hex 32)" >> .env
   ```
2. **Run locally first**:
   ```bash
   bun run http   # http://127.0.0.1:3000/mcp
   ```
   To test through a tunnel (ngrok, cloudflared), add the tunnel's hostname to `ALLOWED_HOSTS`. The server answers 421 to any `Host` header it wasn't told about.
3. **Deploy**: the `Dockerfile` targets Fly, Railway, Render, and Cloud Run. Set `ANTHROPIC_API_KEY`, `CLAUDE_ENVIRONMENT_ID`, `MANAGED_AGENTS_MCP_TOKEN`, `ALLOWED_HOSTS`, and `ALLOWED_AGENT_IDS` as secrets on the platform. The image sets `HOST=0.0.0.0`, and the server will not start on a non-loopback host until `ALLOWED_HOSTS` names the public hostname. Terminate TLS in front of it.

   Cloudflare Workers also works: `WebStandardStreamableHTTPServerTransport` is fetch-native, so swap `process.env` for `env` and `Bun.serve` for `export default { fetch }`.
4. **claude.ai → Settings → Connectors → Add custom connector**:

   | Field | Value |
   |---|---|
   | Name | `Managed Agents` |
   | URL | `https://<your-deploy>/mcp` |
   | Authentication | Bearer token → your `MANAGED_AGENTS_MCP_TOKEN` |

   > **Team and Enterprise orgs:** adding a connector by URL is typically **org-admin only**. Individual users see a curated directory, not a URL field. An admin adds the URL and token once in org settings, and it then appears in every member's connector list to enable. That is the shape you want for rolling out to non-technical users anyway.

5. **Test**: new chat → enable the connector → same prompt as above.
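
The two startup refusals in steps 1 and 3 can be sketched as one guard. `startupError` is a hypothetical name.

```typescript
// Loopback names.
const LOOPBACK = new Set(["127.0.0.1", "localhost", "::1"]);

// Returns the reason the server should refuse to start, or null if it may start.
function startupError(env: Record<string, string | undefined>): string | null {
  const token = env.MANAGED_AGENTS_MCP_TOKEN ?? "";
  if (token.length < 32) return "MANAGED_AGENTS_MCP_TOKEN must be set";

  const host = env.HOST ?? "127.0.0.1"; // default
  if (!LOOPBACK.has(host) && !env.ALLOWED_HOSTS) {
    return `HOST=${host} is not loopback, so ALLOWED_HOSTS is required`;
  }
  return null;
}
```

`openssl rand -hex 32` prints 64 hex characters, so the token from step 1 clears the minimum.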

---

## Relay mode (recommended Project instructions)

Without guidance, the frontend Claude will try to answer the user itself instead of relaying. Put this in a Project's custom instructions:

> You are a frontend for a backend Managed Agent reached through the `managed-agents` MCP tools. On the first user turn: `list_agents` (if needed) → `create_session` → `send_message(user text verbatim)` → `wait_for_idle` → return the `reply` verbatim. On later turns: `send_message` → `wait_for_idle`. Do not answer from your own knowledge, and do not paraphrase the backend's reply. If `wait_for_idle` returns `status: "timeout"`, tell the user it's still running and offer to keep waiting. If it returns any status other than `"idle"` or `"timeout"`, tell the user the turn stopped early and give the status.

---

## Gotchas

### What the token can reach

The caller of these tools is a model, so anyone who can talk to that model effectively holds the bearer token. The server's Anthropic credentials can see **every agent and every session in the workspace**. With no allowlist, so can the caller: `list_agents` enumerates them, `get_agent` returns their full system prompts and tool configs, `create_session` runs any of them on your bill, and any `session_id` the caller learns or guesses can be read, messaged, interrupted, or archived.

`ALLOWED_AGENT_IDS` narrows all of that to the agents you name:

- `list_agents` fetches exactly those agents and nothing else.
- `get_agent` and `create_session` refuse any other `agent_id`.
- Every tool that takes a `session_id` retrieves the session first and refuses unless its agent is on the list. That check runs before the send, interrupt, archive, or stream.
- A refusal says "not available through this server" whether or not the ID exists.
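
The refusal rules above can be sketched as two guards. The function names, the `SessionLookup` shape, and using `null` for "no allowlist" are assumptions, not the contents of `src/scope.ts`.

```typescript
const REFUSAL = "not available through this server";

// Hypothetical lookup: resolves to null when the session does not exist.
type SessionLookup = (sessionId: string) => Promise<{ agentId: string } | null>;

// `allowed === null` stands for "no allowlist configured" (assumption).
function assertAgentAllowed(allowed: Set<string> | null, agentId: string): void {
  if (allowed !== null && !allowed.has(agentId)) throw new Error(REFUSAL);
}

// Run this before the send, interrupt, archive, or stream.
async function assertSessionAllowed(
  allowed: Set<string> | null,
  sessionId: string,
  lookup: SessionLookup,
): Promise<void> {
  if (allowed === null) return;
  const session = await lookup(sessionId);
  // Same message for "missing" and "not yours", so the text reveals nothing.
  if (session === null) throw new Error(REFUSAL);
  assertAgentAllowed(allowed, session.agentId);
}
```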

The check lives in one place, `src/scope.ts`, and `src/tools.ts` runs it from the scope each tool declares at registration. A tool whose scope doesn't match its schema throws when the server starts.
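
One way such a startup check could work, using the three scope values and inferring the expected scope from the input field names. The names `ToolScope` and `checkScope` are hypothetical.

```typescript
// The three scope values.
type ToolScope = "listing" | "agent" | "session";

// Throw at registration if the declared scope disagrees with the input schema.
function checkScope(tool: string, declared: ToolScope, inputFields: string[]): void {
  const expected: ToolScope = inputFields.includes("session_id")
    ? "session"
    : inputFields.includes("agent_id")
      ? "agent"
      : "listing";
  if (declared !== expected) {
    throw new Error(`${tool}: declared scope "${declared}", schema needs "${expected}"`);
  }
}

checkScope("interrupt", "session", ["session_id"]); // passes
```

Failing at startup means a newly added tool that takes a `session_id` can't ship without its check.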

Two more layers are independent of the allowlist. First, every ID is matched against `agent_…` / `sesn_…` / `sevt_…` before it reaches the API, so a model-supplied string never becomes a URL path segment unchecked. Second, for production, give the server an API key from a **dedicated workspace** that holds only the agents it should serve. Then the workspace boundary does the scoping and the allowlist is the second line of defense.

### stdio = your machine, HTTP = the network

Browser claude.ai can't spawn a local process, so stdio only works with Claude Desktop and Claude Code. The HTTP path gets you claude.ai, but now the URL is public and the **bearer token is the gate** in front of everything above. The server compares it in constant time, never logs it, and answers a wrong one with a bare 401. Don't deploy without TLS, and rotate the token like any API key.
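
A common way to do the constant-time comparison, shown as a sketch. Hashing both sides first and the `bearerMatches` name are choices made here, not necessarily what `src/server-http.ts` does.

```typescript
import { createHash, timingSafeEqual } from "node:crypto";

// timingSafeEqual throws on inputs of different lengths, so hash both
// sides to 32 bytes first.
const sha256 = (s: string) => createHash("sha256").update(s).digest();

// Hypothetical helper: true only for "Bearer <token>" with the right token.
function bearerMatches(authorization: string | null, token: string): boolean {
  const prefix = "Bearer ";
  if (authorization === null || !authorization.startsWith(prefix)) return false;
  return timingSafeEqual(sha256(authorization.slice(prefix.length)), sha256(token));
}
```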

### The Host and Origin checks

`src/server-http.ts` answers 421 unless the `Host` header is one it was told about: the loopback names by default, or `ALLOWED_HOSTS`. It answers 403 to any request that carries an `Origin` header not in `ALLOWED_ORIGINS`. Server-to-server MCP clients send no `Origin`, so this only stops browsers. Together they close DNS rebinding against a server running on your laptop, where a web page you visit resolves its own hostname to `127.0.0.1` and talks to your local port.
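
A minimal sketch of both checks. `rejectStatus` is a hypothetical name.

```typescript
// Returns the status to reject with, or null to let the request through.
function rejectStatus(
  hostHeader: string | null,
  originHeader: string | null,
  allowedHosts: Set<string>,
  allowedOrigins: Set<string>,
): 421 | 403 | null {
  // allowedHosts entries include the port if clients send one.
  if (hostHeader === null || !allowedHosts.has(hostHeader)) return 421;
  // Server-to-server MCP clients send no Origin header, so they pass this check.
  if (originHeader !== null && !allowedOrigins.has(originHeader)) return 403;
  return null;
}
```

In a rebinding attack the browser still sends the attacker's hostname as `Host`, so the request fails the first check even though it reached `127.0.0.1`.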

### Replies are untrusted text

`wait_for_idle` and `list_events` hand the backend agent's words to the frontend model. That agent may have read web pages or repo files, so treat its output as data. The tools return it inside a JSON text block, the tool descriptions are fixed strings, and `list_events` clips each field at 4,000 characters and returns a page of at most 500 events. The relay instructions above tell the frontend to pass the reply through, not to act on it.
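
A sketch of those output limits. The two numbers come from above, while the helper names are hypothetical.

```typescript
const MAX_FIELD_CHARS = 4000;
const MAX_EVENTS = 500;

// Clip each field of one event.
function clip(event: Record<string, string>): Record<string, string> {
  return Object.fromEntries(
    Object.entries(event).map(([k, v]) => [k, v.slice(0, MAX_FIELD_CHARS)]),
  );
}

// Wrap one page of events as JSON inside a text block.
function toTextBlock(events: Record<string, string>[]): { type: "text"; text: string } {
  const page = events.slice(0, MAX_EVENTS).map((e) => clip(e));
  return { type: "text", text: JSON.stringify(page) };
}
```

Clipping bounds the size of the output. It does not make the content safe to follow.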

### `idle` means finished, and nothing else does

`wait_for_idle` returns `status: "idle"` only when the agent ended its turn. The other statuses:

- `requires_action`: it is parked on a tool approval or a custom tool result that this server has no way to supply.
- `retries_exhausted` and `budget_reached`: it gave up or hit its cap.
- `refusal`: its response was refused, for example by a safety classifier.
- `terminated`: the session is gone.
- `timeout`: it is still running.

With `requires_action`, `retries_exhausted`, `budget_reached`, `refusal`, or `terminated`, `reply` may hold a half-finished preamble.
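
A caller can encode those statuses as a lookup table, as in this sketch. The status strings come from above, while `WaitStatus`, `NextStep`, and `finalReply` are hypothetical names.

```typescript
type WaitStatus =
  | "idle" | "timeout" | "requires_action" | "retries_exhausted"
  | "budget_reached" | "refusal" | "terminated";

// Hypothetical labels for what the caller should do next.
type NextStep = "show_reply" | "wait_again" | "report_stop";

// Record<WaitStatus, ...> makes the compiler flag any status left unmapped.
const NEXT_STEP: Record<WaitStatus, NextStep> = {
  idle: "show_reply",
  timeout: "wait_again",
  requires_action: "report_stop",
  retries_exhausted: "report_stop",
  budget_reached: "report_stop",
  refusal: "report_stop",
  terminated: "report_stop",
};

// Only an idle turn yields a reply that can be treated as complete.
function finalReply(waitStatus: WaitStatus, reply: string): string | null {
  return NEXT_STEP[waitStatus] === "show_reply" ? reply : null;
}
```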

### Long turns vs tool timeout

`wait_for_idle` blocks, and the deadline is real: a timer drops the stream at `timeout_sec` even if the session emits nothing. If the agent runs for minutes (big repo clone, many tool calls), the MCP client may time out the tool call first. Mitigations: pass a smaller `timeout_sec` and loop (`status: "timeout"` comes with `last_event_id`, so call again), or have Claude poll `get_session` + `list_events(after_id=...)`.
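
The first mitigation, sketched as a bounded loop. `WaitCall` is a hypothetical wrapper around the tool.

```typescript
type WaitResult = { status: string; reply: string; last_event_id?: string };

// Hypothetical wrapper.
type WaitCall = (timeoutSec: number) => Promise<WaitResult>;

// Wait in short slices so no single tool call outlives the client's timeout.
async function waitInSlices(
  wait: WaitCall,
  sliceSec: number,
  maxSlices: number,
): Promise<WaitResult> {
  let result = await wait(sliceSec);
  for (let i = 1; i < maxSlices && result.status === "timeout"; i++) {
    result = await wait(sliceSec);
  }
  return result; // status is still "timeout" if the slices ran out
}
```

The sketch returns only the last slice's result. `list_events` has the full log if earlier text matters.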

Over HTTP there is a second clock. Nothing is written to the response while the agent works, and Bun closes a connection that has been silent for `idleTimeout` seconds (10 by default). Proxies and load balancers do the same. `src/server-http.ts` sets the transport's SSE keep-alive comment to every 5 seconds and Bun's `idleTimeout` to 30, so a quiet wait survives. If a proxy in front of your deploy still cuts long calls, its own idle timeout is shorter than 5 seconds or it buffers SSE.
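
The condition is that the keep-alive interval must be shorter than every idle timeout on the path. A small sketch, assuming no hop buffers SSE. `survivesQuietWait` and the 3-second proxy are hypothetical.

```typescript
// True if a keep-alive reaches every hop before that hop's idle timer fires.
// Assumes no hop buffers the SSE stream.
function survivesQuietWait(keepAliveSec: number, idleTimeoutsSec: number[]): boolean {
  return idleTimeoutsSec.every((limit) => keepAliveSec < limit);
}

const bunDefault = survivesQuietWait(Infinity, [10]); // false: no keep-alive, default timeout
const asConfigured = survivesQuietWait(5, [30]); // true
const tightProxy = survivesQuietWait(5, [30, 3]); // false: hypothetical 3-second proxy
```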

### Billing

Usage bills to the Anthropic credentials in the server config, not to the chat user's account. That's the point (non-technical users, no keys), but size the workspace limits accordingly. An agent-level session budget is the other lever.

### Deliberately not exposed

| Endpoint | Why not |
|---|---|
| `agents.archive` | Permanent, no undo. One bad tool call bricks a prod agent |
| `agents.create` / `update` | Authoring belongs in the `ant` CLI or the Console, not a chat turn |
| `sessions.list` | Would enumerate every session in the workspace. Add it only with the allowlist filter `listAgents` uses |
| `sessions.delete`, `environments.*` | Destructive infra ops |
| `vaults.*`, `credentials.*` | Secrets |
| `sessions.resources.add` | Needs tokens or file IDs the chat user won't have |

Exposing one of these takes a function in `src/managed-agents.ts` plus a registration, with its scope, in `src/tools.ts`.

---

## Debugging

| Symptom | Check |
|---|---|
| Desktop shows no `managed-agents` tools | Config path wrong, or `bun` not on PATH for the Desktop process (use an absolute path to `bun`). Check Desktop's MCP logs. |
| `CLAUDE_ENVIRONMENT_ID is required` | `env` block missing from the Desktop config. Desktop doesn't pass your shell's environment to the stdio server. With Claude Code, check the `--env-file` path. |
| `ALLOWED_AGENT_IDS has an entry that is not an agent ID` | A typo or a stray space-separated value. The list is comma-separated `agent_…` IDs, and the server stops on a bad one so a typo can't pass for a working allowlist. |
| A tool answers "not available through this server" | The agent, or the session's agent, is not in `ALLOWED_AGENT_IDS`. The message is the same if the ID doesn't exist. |
| `wait_for_idle` returns empty `reply` | The agent went idle without emitting text (for example only tool calls), or `status` is not `"idle"`. `list_events` shows the full log. |
| Every turn starts a new session | Claude isn't threading `session_id`. Tighten the Project instructions. |
| `FATAL: MANAGED_AGENTS_MCP_TOKEN must be set` | Not in `.env`, or shorter than 32 characters. `bun run http` loads `.env` from this directory. |
| `FATAL: HOST=… is not loopback, so ALLOWED_HOSTS is required` | You set `HOST=0.0.0.0` (the Docker image does). Name the public hostname in `ALLOWED_HOSTS`. |
| HTTP 421 | The `Host` header isn't in `ALLOWED_HOSTS`. Add the tunnel or deploy hostname, with the port if the client sends one. |
| HTTP 403 | The request carried an `Origin` header that isn't in `ALLOWED_ORIGINS`. A browser is calling, not an MCP client. |
| HTTP 401, or the connector shows "couldn't connect" | URL wrong, server not reachable, or token mismatch. |
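
The `ALLOWED_AGENT_IDS` error in the table comes from parsing that fails closed. A sketch, treating an unset value as "no allowlist". `parseAllowedAgentIds` is a hypothetical name.

```typescript
// Returns null when no allowlist is configured (the variable is unset).
function parseAllowedAgentIds(raw: string | undefined): Set<string> | null {
  if (raw === undefined) return null;
  const ids = raw.split(",").map((id) => id.trim());
  // One bad entry stops startup instead of being skipped.
  if (ids.some((id) => !/^agent_\S+$/.test(id))) {
    throw new Error("ALLOWED_AGENT_IDS has an entry that is not an agent ID");
  }
  return new Set(ids);
}
```

A space-separated value such as `agent_a agent_b` arrives as a single entry containing a space, so it fails the match.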
